# Create custom skills
Source: https://claude.com/docs/skills/how-to

Create a custom skill for Claude: write the SKILL.md file, add resources and scripts, package the skill, and test it.

A custom skill is a folder with a `SKILL.md` file of instructions, and optionally scripts and reference files, that Claude loads when a task matches the skill's description. This guide is for anyone writing a skill of their own. It explains how to create, structure, and test one.

If you already know what the skill should do, start with the [directory structure](#directory-structure). If you're not sure a skill is the right tool, read [Decide what skill to create](#decide-what-skill-to-create) first.

> [!NOTE]
>
> Skills follow the [Agent Skills specification](https://agentskills.io/specification). See the specification for more in-depth information.

## Decide what skill to create

A skill pays off when Claude does a task for you repeatedly and you want it done the same way every time. Good candidates are tasks where you find yourself correcting Claude with the same instructions, such as a report format your team uses, a review checklist, a multi-step procedure, or work that needs a reference file or a script to come out right. A skill can also teach Claude how your team uses a tool you've connected, such as which project new issues go in and which labels and template to use in your issue tracker. Write the skill once, and Claude applies it whenever a request matches the skill's description, for you and for anyone you share it with.

A skill isn't the right tool for everything:

* **A one-off task**: describe what you want in the conversation instead
* **Live data from another service**: that's what an [MCP connector](/docs/connectors/getting-started) provides. A skill can tell Claude how to use a connector, but it can't reach the service itself
* **Instructions for every conversation**: put those in your [personal preferences or project instructions](https://support.claude.com/en/articles/10185728-understanding-claude-s-personalization-features) rather than a skill, which loads only when a task matches

To start, write down the task in one sentence and what a good result looks like. That sentence becomes the skill's `description`, and the rest becomes the instructions. If you'd rather have Claude draft the skill with you, ask it to use the [skill-creator skill](#measure-whether-the-skill-improves-the-output), then edit what it produces.

## Directory structure

A skill is a folder named after the skill. The only required file is `SKILL.md`; the other folders are optional and hold material that `SKILL.md` points Claude to.

This example skill, `brand-guidelines`, has one of each kind of file a skill can carry. Each entry explains what the file is for and shows a minimal example.

**`SKILL.md`**: the one required file. Its frontmatter names and describes the skill, and Claude reads the `description` to decide when the skill applies. The body holds the instructions Claude follows once it does. In this example, the skill applies Acme's brand guidelines and tells Claude where the supporting files are:

```markdown SKILL.md theme={null}
---
name: brand-guidelines
description: Apply Acme Corp brand guidelines to presentations and documents, including official colors, fonts, and logo usage.
---
Use these guidelines whenever you produce a document or deck for Acme.

1. Use the colors and fonts in the sections below.
2. For wording, follow `references/voice-and-tone.md`.
3. For slides, start from `assets/slide-template.md`.
4. Before you finish, run `python3 ${CLAUDE_SKILL_DIR}/scripts/check_contrast.py` on any color pairs you chose.
```

**`references/`**: longer background that Claude reads only when a step calls for it, so it doesn't crowd `SKILL.md`. Mention the file by path at the step where Claude needs it. In this example, the file holds the writing rules that step 2 of the instructions points to:

```markdown references/voice-and-tone.md theme={null}
# Voice and tone
- Write in the second person and the present tense.
- Prefer short sentences. Avoid exclamation marks.
- Product names are always capitalized: Acme Cloud, Acme Sync.
```

**`assets/`**: templates, images, and data files that Claude copies or fills in rather than reads for guidance. In this example, the asset is the slide outline that step 3 tells Claude to start from:

```markdown assets/slide-template.md theme={null}
# [Deck title]
## Agenda
## [Section 1]
## [Section 2]
## Next steps
```

**`scripts/`**: code that Claude runs while following the skill, for work that is more reliable as a program than as instructions. Reference it from `SKILL.md` with `${CLAUDE_SKILL_DIR}` so the path resolves wherever the skill is installed. In this example, the script checks that a text and background color pair has enough contrast:

```python scripts/check_contrast.py theme={null}
import sys

def luminance(hex_color):
    r, g, b = (int(hex_color[i:i+2], 16) / 255 for i in (1, 3, 5))
    f = lambda c: c / 12.92 if c <= 0.03928 else ((c + 0.055) / 1.055) ** 2.4
    return 0.2126 * f(r) + 0.7152 * f(g) + 0.0722 * f(b)

fg, bg = sys.argv[1], sys.argv[2]
l1, l2 = sorted((luminance(fg), luminance(bg)), reverse=True)
ratio = (l1 + 0.05) / (l2 + 0.05)
print(f"{ratio:.2f}", "OK" if ratio >= 4.5 else "LOW")
```
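
Written as formulas, the script's arithmetic looks roughly like this. The symbols are introduced here for illustration: $R$, $G$, and $B$ are the channel values divided by 255, and $L_1$ and $L_2$ are the luminances of the lighter and darker color.

$$
f(c) = \begin{cases} c / 12.92 & c \le 0.03928 \\ \left( \dfrac{c + 0.055}{1.055} \right)^{2.4} & c > 0.03928 \end{cases}
$$

$$
L = 0.2126\, f(R) + 0.7152\, f(G) + 0.0722\, f(B), \qquad \text{ratio} = \frac{L_1 + 0.05}{L_2 + 0.05}
$$

For black text on white, $L_1 = 1$ and $L_2 = 0$, so the ratio is $1.05 / 0.05 = 21$, the highest possible value. The 4.5 cutoff matches the WCAG AA minimum for normal-size text.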

As a plain tree, the same skill looks like this. The directory name must match the `name` field in your `SKILL.md`, and everything except `SKILL.md` is optional:

```text theme={null}
brand-guidelines/
├── SKILL.md              # required: frontmatter and instructions
├── references/           # optional: documentation Claude reads when a step calls for it
│   └── voice-and-tone.md
├── assets/               # optional: templates and files Claude copies or fills in
│   └── slide-template.md
└── scripts/              # optional: code Claude runs while following the skill
    └── check_contrast.py
```
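
If you create skills often, you can generate this layout so the directory name and the `name` field can't drift apart. This is a minimal sketch: `scaffold_skill` is a hypothetical helper, and it assumes the description is a single line that needs no YAML quoting.

```python
import tempfile
from pathlib import Path


def scaffold_skill(parent, name, description):
    """Hypothetical helper: create <parent>/<name>/ with SKILL.md and the optional folders."""
    skill_dir = Path(parent) / name  # the folder reuses the value of the `name` field
    for folder in ("references", "assets", "scripts"):
        (skill_dir / folder).mkdir(parents=True, exist_ok=True)
    # Assumption: the description is one line with no characters that need YAML quoting.
    # Mode "x" raises an error instead of overwriting an existing SKILL.md.
    with open(skill_dir / "SKILL.md", "x", encoding="utf-8") as skill_md:
        skill_md.write(f"---\nname: {name}\ndescription: {description}\n---\n")
    return skill_dir


with tempfile.TemporaryDirectory() as tmp:
    skill = scaffold_skill(tmp, "brand-guidelines", "Apply Acme Corp brand guidelines.")
    created = sorted(path.name for path in skill.iterdir())
    print(created)  # ['SKILL.md', 'assets', 'references', 'scripts']
```

Delete any optional folder you don't end up using.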

## Create a `SKILL.md` file

The `SKILL.md` file must start with YAML frontmatter containing the required metadata, followed by Markdown instructions.

### Required fields

A `SKILL.md` file starts with YAML frontmatter that names and describes the skill:

```markdown SKILL.md theme={null}
---
name: brand-guidelines
description: Apply Acme Corp brand guidelines to presentations and documents, including official colors, fonts, and logo usage.
---
```

Both frontmatter fields are required:

| Field | Type | Description |
| :- | :- | :- |
| `name` | string | Lowercase letters, numbers, and hyphens only, up to 64 characters. Must match the skill's directory name |
| `description` | string | What the skill does and when to use it. Claude reads this to decide when to load the skill. Up to 1,024 characters, the limit in the [Agent Skills specification](https://agentskills.io/specification) |
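
The rules in the table can be sketched as a few checks. `check_fields` is a hypothetical helper that covers only these rules, assumes "lowercase letters" means ASCII `a` to `z`, and isn't a substitute for the specification, which may define more.

```python
import re


def check_fields(name, description, dir_name):
    """Hypothetical helper: return one message per rule from the table that fails."""
    problems = []
    # Assumption: lowercase letters means ASCII a-z.
    if not re.fullmatch(r"[a-z0-9-]{1,64}", name):
        problems.append("name: use 1-64 lowercase letters, numbers, or hyphens")
    if name != dir_name:
        problems.append("name: must match the directory name")
    if not 1 <= len(description) <= 1024:
        problems.append("description: must be 1-1,024 characters")
    return problems


print(check_fields("brand-guidelines", "Apply brand guidelines.", "brand-guidelines"))  # []
print(check_fields("Brand_Guidelines", "Apply brand guidelines.", "brand-guidelines"))
```

The second call reports two problems: the name has uppercase letters and an underscore, and it doesn't match the directory.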

### Write the instructions

After the frontmatter, the rest of the file is the instructions Claude follows when the skill loads, written as ordinary text. You can add headings, lists, and bold with Markdown formatting, the lightweight markup many note-taking apps use, but plain paragraphs work too. Useful things to include:

* Step-by-step procedures
* Examples of inputs and outputs
* Templates or formatting requirements
* Edge cases to handle

Keep your main `SKILL.md` under 500 lines. Move detailed reference material to separate files.

For [Claude Desktop on third-party (3P)](/docs/third-party/claude-desktop/overview) and Claude Code, use either of these forms for a dollar amount below the frontmatter in `SKILL.md`:

* **A backslash before the dollar sign, such as `\$5,000`**: both products remove the backslash. Keep the backslash out of the `description`
* **No dollar sign, such as `USD 5,000`**: Claude's output can then say USD too

Otherwise, both products can treat the `$5` in `$5,000` as an [argument placeholder](https://code.claude.com/docs/en/skills#available-string-substitutions). The `$5` can become a word that someone types after [selecting the skill with `/`](/docs/skills/overview#find-turn-on-and-use-skills) in the app's message box or at the Claude Code prompt.
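
To find amounts you missed, you could scan the text below the frontmatter for a dollar sign that is followed by a digit and has no backslash before it. `unescaped_amounts` and the sample skill are hypothetical, and the sketch assumes the frontmatter is delimited by the first two `---` lines.

```python
import re

# A "$" with no backslash before it, followed by digits and optional thousands groups.
AMOUNT = re.compile(r"(?<!\\)\$\d+(?:,\d{3})*")


def unescaped_amounts(skill_md):
    """Hypothetical helper: list unescaped dollar amounts below the frontmatter."""
    # Assumption: the first two "---" lines open and close the frontmatter.
    body = skill_md.split("---\n", 2)[2]
    return AMOUNT.findall(body)


sample = (
    "---\nname: expense-policy\ndescription: Review expenses over $1,000.\n---\n"
    "Flag items over $5,000.\n"
    "Escalate above \\$10,000 or USD 20,000.\n"
)
print(unescaped_amounts(sample))  # ['$5,000']
```

The helper reports matches instead of rewriting them, because a match can also be an argument placeholder you wrote on purpose.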

### Complete example

```markdown SKILL.md theme={null}
---
name: brand-guidelines
description: Apply Acme Corp brand guidelines to presentations and documents, including official colors, fonts, and logo usage.
---

# Brand Guidelines

Apply these standards when creating presentations, documents, or marketing materials for Acme Corp.

## Brand colors

- Primary: #FF6B35 (Coral)
- Secondary: #004E89 (Navy Blue)
- Accent: #F7B801 (Gold)
- Neutral: #2E2E2E (Charcoal)

## Typography

- Headers: Montserrat Bold
- Body text: Open Sans Regular
- Size guidelines: H1 32pt, H2 24pt, Body 11pt

## Logo usage

Use the full-color logo on light backgrounds and the white logo on dark backgrounds. Maintain a minimum spacing of 0.5 inches around the logo.

## When to apply

Apply these guidelines when creating:
- PowerPoint presentations
- Word documents for external sharing
- Marketing materials
- Reports for clients

See the [assets/](assets/) folder for logo files and font downloads.
```

## Add resources

Claude reads all of `SKILL.md` every time the skill loads, so anything long that Claude needs only some of the time is better kept in a separate file that `SKILL.md` points to. Claude then opens that file only when a step calls for it, which keeps the skill quick to load and leaves more of the conversation for your actual task. Separate files also let a skill carry things that aren't instructions at all, such as a template to fill in or a table to look values up in. Put them in folders next to `SKILL.md`:

* **`references/`**: additional documentation Claude can read when needed
* **`assets/`**: templates, images, lookup tables, and schemas
* **`scripts/`**: executable code, which [Add scripts](#add-scripts) covers

Mention each file in `SKILL.md` at the step where Claude should use it, for example "Fill in `assets/report-template.md`", so Claude knows when to open it. Keep each file focused on one thing.
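
A file that `SKILL.md` never mentions is easy to overlook. One way to spot these files is to compare the folder contents with the text. `unmentioned_files` and the file names in this sketch are hypothetical, and it assumes you mention files by their path relative to the skill folder.

```python
import tempfile
from pathlib import Path


def unmentioned_files(skill_dir):
    """Hypothetical helper: list resource files whose path never appears in SKILL.md."""
    skill_dir = Path(skill_dir)
    text = (skill_dir / "SKILL.md").read_text(encoding="utf-8")
    missing = []
    for folder in ("references", "assets", "scripts"):
        if not (skill_dir / folder).is_dir():
            continue  # these folders are optional
        for path in (skill_dir / folder).rglob("*"):
            # Assumption: files are mentioned by relative path, such as assets/x.md.
            relative = path.relative_to(skill_dir).as_posix()
            if path.is_file() and relative not in text:
                missing.append(relative)
    return sorted(missing)


with tempfile.TemporaryDirectory() as tmp:
    skill = Path(tmp)
    (skill / "assets").mkdir()
    (skill / "assets" / "report-template.md").write_text("# Report\n", encoding="utf-8")
    (skill / "assets" / "old-template.md").write_text("# Old\n", encoding="utf-8")
    (skill / "SKILL.md").write_text("Fill in `assets/report-template.md`.\n", encoding="utf-8")
    unmentioned = unmentioned_files(skill)
    print(unmentioned)  # ['assets/old-template.md']
```

Treat the result as a list to review: a file that only a script or a reference file uses also shows up.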

## Add scripts

A skill can include scripts that Claude runs while following it, in any language available where the skill runs. In Claude Code, that's whatever is installed on your machine; in chat on claude.ai, it's what the code execution environment provides. Put scripts in a `scripts/` folder inside the skill's own folder, next to `SKILL.md`. In a plugin, that looks like this:

```text theme={null}
my-plugin/
└── skills/
    └── render-chart/
        ├── SKILL.md
        └── scripts/
            └── render.py
```

In `SKILL.md`, write the script's path with `${CLAUDE_SKILL_DIR}`, for example `python3 ${CLAUDE_SKILL_DIR}/scripts/render.py`. Claude Code and Cowork replace `${CLAUDE_SKILL_DIR}` with the skill's folder when the skill loads. It's a placeholder in the skill text, not an environment variable. In chat on claude.ai, the skill's whole folder, scripts included, is copied into the code execution sandbox, so also keep the path readable relative to `SKILL.md`, such as `scripts/render.py`.
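
Because `${CLAUDE_SKILL_DIR}` isn't an environment variable, a script can't count on reading it at run time. A script that needs another file from the skill can work out the folder from its own location instead. In this sketch, `asset_path` and `chart-style.json` are hypothetical, and the script is assumed to sit directly in `scripts/`.

```python
from pathlib import Path


def asset_path(script_file, name):
    """Hypothetical helper: locate a file in assets/ from the script's own path."""
    # Assumption: the script is at <skill folder>/scripts/<script>, so go up two levels.
    skill_dir = Path(script_file).resolve().parent.parent
    return skill_dir / "assets" / name


script = "/path/to/my-plugin/skills/render-chart/scripts/render.py"
style_file = asset_path(script, "chart-style.json")  # hypothetical asset name
print(style_file)
```

Inside `render.py`, you would call `asset_path(__file__, "chart-style.json")`, which points to the same file whatever the working directory is.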

In Claude Code, running a script is a Bash tool call, so it needs your permission. [`claude -p`](https://code.claude.com/docs/en/headless) can't stop to ask, so when you test with it, allow the script on the command line, for example `--allowedTools "Bash(python3 /path/to/my-plugin/skills/render-chart/scripts/render.py *)"`. Use the script's absolute path: Claude runs the script by that path, and `Bash()` rules match the whole command line. A rule that names the exact path approves only that script, while a wildcard before the path would approve more than you intend.
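
If you script these tests, you can build the rule from the script's absolute path rather than typing it. This sketch only assembles and prints the command. `headless_command` and the prompt are hypothetical, and it assumes the plugin is already loaded in Claude Code from that same path.

```python
import os
import shlex


def headless_command(script, prompt):
    """Hypothetical helper: build a `claude -p` call that allows one script."""
    # The exact path comes first; the trailing * covers only the script's arguments.
    rule = f"Bash(python3 {os.path.abspath(script)} *)"
    return ["claude", "-p", prompt, "--allowedTools", rule]


# Assumption: this path is where Claude Code loads the plugin from.
command = headless_command(
    "my-plugin/skills/render-chart/scripts/render.py",
    "Render a chart from data.csv",  # hypothetical prompt
)
print(shlex.join(command))  # quoted so you can paste it into a shell
```

To run it, pass the list to `subprocess.run`, which hands the rule over as one argument without shell quoting.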

Don't put API keys, passwords, or other credentials in a script or anywhere else in the skill: everyone you share the skill with receives its files. When a script needs to reach an outside service, have Claude use a [connector](/docs/connectors/getting-started) for that service instead, so each person signs in with their own account.
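
A quick scan before you share can catch the most obvious mistakes. This is a rough heuristic, not a secret scanner: `possible_secrets` and its pattern are assumptions, and it misses any credential that isn't assigned to a name like `api_key` or `password`.

```python
import re
import tempfile
from pathlib import Path

# Assumption: a credential-like name, then ":" or "=", then 8 or more characters.
SUSPECT = re.compile(
    r"(api[_-]?key|password|secret|token)\s*[:=]\s*['\"]?[^\s'\"]{8,}", re.IGNORECASE
)


def possible_secrets(skill_dir):
    """Hypothetical helper: return (relative path, line number) for each suspect line."""
    skill_dir = Path(skill_dir)
    hits = []
    for path in sorted(skill_dir.rglob("*")):
        if not path.is_file():
            continue
        # errors="ignore" keeps binary assets such as images from stopping the scan.
        lines = path.read_text(encoding="utf-8", errors="ignore").splitlines()
        for number, line in enumerate(lines, start=1):
            if SUSPECT.search(line):
                hits.append((path.relative_to(skill_dir).as_posix(), number))
    return hits


with tempfile.TemporaryDirectory() as tmp:
    (Path(tmp) / "scripts").mkdir()
    code = 'import sys\nAPI_KEY = "placeholder-value"\n'
    (Path(tmp) / "scripts" / "render.py").write_text(code, encoding="utf-8")
    hits = possible_secrets(tmp)
    print(hits)  # [('scripts/render.py', 2)]
```

An empty result doesn't prove the skill is clean, so still read the files before you share them.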

## Package your skill

You [upload a skill](#upload-the-skill) to Claude as a ZIP file. Put the skill directory itself at the top level of the ZIP, so the packaged file looks like this:

```text theme={null}
my-skill.zip
└── my-skill/
    ├── SKILL.md
    └── scripts/
```

**1. Check the directory name**

Make sure the directory name matches the `name` field in `SKILL.md`.

**2. Zip the directory from its parent folder**

Where the `zip` command is available, such as on macOS and Linux, run it from the folder that contains the skill directory, so the directory becomes the top level of the archive:

```bash theme={null}
zip -r my-skill.zip my-skill/
```

If you use another tool to create the ZIP, compress the skill folder itself rather than the files inside it.

**3. Confirm the structure**

List the archive to see how it's laid out:

```bash theme={null}
unzip -l my-skill.zip
```

If `SKILL.md` appears without the `my-skill/` prefix, you zipped the contents instead of the folder. To put the folder at the top level, zip again from the parent folder.
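
Where `zip` and `unzip` aren't available, Python's standard library can cover steps 2 and 3. This is a minimal sketch; `package_skill` and `has_top_level_folder` are hypothetical helper names.

```python
import shutil
import tempfile
import zipfile
from pathlib import Path


def package_skill(skill_dir):
    """Hypothetical helper: write <name>.zip next to the skill folder and return its path."""
    skill_dir = Path(skill_dir).resolve()
    # root_dir is the parent, so every entry starts with the skill folder's name.
    return shutil.make_archive(
        str(skill_dir), "zip", root_dir=str(skill_dir.parent), base_dir=skill_dir.name
    )


def has_top_level_folder(zip_path, name):
    """Hypothetical helper: check that SKILL.md sits inside <name>/ in the archive."""
    with zipfile.ZipFile(zip_path) as archive:
        return f"{name}/SKILL.md" in archive.namelist()


with tempfile.TemporaryDirectory() as tmp:
    skill = Path(tmp) / "my-skill"
    skill.mkdir()
    (skill / "SKILL.md").write_text("---\nname: my-skill\n---\n", encoding="utf-8")
    layout_ok = has_top_level_folder(package_skill(skill), "my-skill")
    print(layout_ok)  # True
```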

To check the skill's contents rather than the archive shape, [validate it before uploading](#before-uploading) with `skills-ref validate` or `claude plugin validate`, or ask Claude to review the folder against the [Agent Skills specification](https://agentskills.io/specification).

## Test your skill

Test the skill's files before you upload it, try it in Claude Code if you have it, upload it, confirm that Claude loads it, and then measure whether it improves Claude's output.

### Before uploading

Before you upload the ZIP, check the skill's files:

**1. Review SKILL.md**

Read `SKILL.md` from top to bottom and rewrite any instruction that could be read more than one way.

**2. Check the description**

Verify that the description says both what the skill does and when Claude should use it.

**3. Check referenced files**

Check that every file `SKILL.md` mentions exists at the path it gives.

**4. Validate the skill**

Check the frontmatter against the Agent Skills specification with the [`skills-ref` reference tool](https://github.com/agentskills/agentskills/tree/main/skills-ref). It isn't preinstalled: clone that repository and install it into a Python virtual environment as its README describes, which puts `skills-ref` on your `PATH` while the environment is active. Then, from the folder that contains the skill directory, run:

```bash theme={null}
skills-ref validate ./my-skill
```

A skill that passes prints `Valid skill: ./my-skill`. Otherwise the command lists each problem, such as a `name` that doesn't match the directory or a frontmatter field the specification doesn't define.

If the skill is inside a plugin folder, running `claude plugin validate ./my-plugin` in your terminal also parses each skill's frontmatter: it reports a `SKILL.md` whose frontmatter doesn't parse, and prints `✔ Validation passed` when the plugin passes.
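
Step 3 is also easy to automate, along with the 500-line guideline for `SKILL.md`. In this sketch, `preflight` is a hypothetical helper, and it assumes referenced paths start with `references/`, `assets/`, or `scripts/` and contain no spaces.

```python
import re
import tempfile
from pathlib import Path

# Assumption: paths start with a standard folder name and contain no spaces.
REFERENCE = re.compile(r"(?:references|assets|scripts)/[\w./-]*\w")


def preflight(skill_dir):
    """Hypothetical helper: report missing referenced files and an overlong SKILL.md."""
    skill_dir = Path(skill_dir)
    text = (skill_dir / "SKILL.md").read_text(encoding="utf-8")
    problems = [
        f"missing: {ref}"
        for ref in sorted(set(REFERENCE.findall(text)))
        if not (skill_dir / ref).exists()
    ]
    if len(text.splitlines()) >= 500:
        problems.append("SKILL.md has 500 lines or more")
    return problems


with tempfile.TemporaryDirectory() as tmp:
    skill = Path(tmp)
    (skill / "scripts").mkdir()
    (skill / "scripts" / "render.py").write_text("", encoding="utf-8")
    (skill / "SKILL.md").write_text(
        "Run `${CLAUDE_SKILL_DIR}/scripts/render.py`, then read `references/style.md`.\n",
        encoding="utf-8",
    )
    problems = preflight(skill)
    print(problems)  # ['missing: references/style.md']
```

A URL that contains one of those folder names also matches the pattern, so check each report before you act on it.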

### In Claude Code

If you use [Claude Code](https://code.claude.com/docs/en/overview), you can try the skill from your terminal without uploading it. Copy the skill folder into `~/.claude/skills/`, so the file sits at `~/.claude/skills/my-skill/SKILL.md`, then start `claude` in any project. Describe a task the skill's `description` covers and check that Claude uses it, or type `/my-skill` to run it directly. If Claude doesn't pick the skill up on its own, revise the description. [Extend Claude with skills](https://code.claude.com/docs/en/skills) covers the other places Claude Code loads skills from, including a project's `.claude/skills/` folder and plugins.
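
While you revise the skill, you may want to repeat that copy after each edit. A minimal sketch, assuming Python 3.8 or later; `install_skill` is a hypothetical helper, and the demo copies into a temporary folder so it doesn't touch your real skills.

```python
import shutil
import tempfile
from pathlib import Path


def install_skill(skill_dir, skills_root=None):
    """Hypothetical helper: copy the skill folder into ~/.claude/skills/ by default."""
    if skills_root is None:
        skills_root = Path.home() / ".claude" / "skills"
    source = Path(skill_dir).resolve()
    target = Path(skills_root) / source.name
    # dirs_exist_ok (Python 3.8+) overwrites matching files on repeat runs.
    shutil.copytree(source, target, dirs_exist_ok=True)
    return target / "SKILL.md"


with tempfile.TemporaryDirectory() as tmp:
    skill = Path(tmp) / "my-skill"
    skill.mkdir()
    (skill / "SKILL.md").write_text("---\nname: my-skill\n---\n", encoding="utf-8")
    installed = install_skill(skill, Path(tmp) / "skills")
    relative = installed.relative_to(tmp).as_posix()
    copied = installed.is_file()
    print(relative, copied)  # skills/my-skill/SKILL.md True
```

The copy doesn't delete anything, so a file you remove from the source folder stays in the installed copy until you delete it there too.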

### Upload the skill

You can upload a skill to your own account in [claude.ai](https://claude.ai) or the [desktop app](https://claude.com/download). On [Team and Enterprise plans](https://claude.com/pricing), you need [skills turned on](/docs/skills/overview), and these settings must allow uploads:

* **The User-created skills or Members can create plugins toggle**: it must be on for the organization. To find the toggle, see [Control what members add themselves](/docs/plugins/admin#control-what-members-add-themselves)
* **Your custom role, on Enterprise**: if you have [custom roles](https://support.claude.com/en/articles/13930452-manage-custom-roles-on-enterprise-plans), at least one of them must include **Create skills**

If either setting blocks uploads, the upload option doesn't appear. Ask an Owner to change the setting.

To upload a skill, follow these steps:

**1. Open your skills**

In claude.ai, go to [your skills](https://claude.ai/customize/skills/yours). In the desktop app, select [**Customize**](https://claude.ai/customize) in the sidebar, then **Skills**, or select **Plugins** if the sidebar shows that instead.

**2. Choose to upload**

Select **Add**, then **Upload skill**. If the menu doesn't show **Upload skill**, select **Upload plugin**.

**3. Add the file**

Drop in your ZIP file or browse for it. You can also add a `.skill` file, or a single `.md` file whose frontmatter has the `name` and `description` fields. On the **Plugins** page, **Upload skill** starts the upload as soon as you add the file.

**4. Finish the upload**

If the page shows an **Upload** button, select it. The skill is then listed with your skills.

### After uploading

After you upload, confirm that Claude loads the skill when it should:

**1. Turn the skill on**

In claude.ai, go to [your skills](https://claude.ai/customize/skills/yours). In the desktop app, select [**Customize**](https://claude.ai/customize) in the sidebar, then **Skills**, or select **Plugins** if the sidebar shows that instead. Then turn the skill on.

**2. Try prompts that should trigger it**

Send requests that the skill's description covers, and review Claude's thinking to confirm that it loads the skill.

**3. Iterate on the description**

If Claude doesn't load the skill when you expect it to, revise the description to include the words a request for that task would use, then try the prompts again.

### Measure whether the skill improves the output

Trying a few prompts tells you whether the skill loads, not whether Claude's answers are better with it. To check that, use [`skill-creator`](https://github.com/anthropics/skills/tree/main/skills/skill-creator), a skill from Anthropic that runs your skill on test prompts you agree on, shows you the results, and helps you revise it. On claude.ai, check that `skill-creator` is turned on in [your skills](https://claude.ai/customize/skills/yours), then ask Claude to evaluate your skill.

`skill-creator` does more in Cowork and Claude Code than in chat:

* **Chat**: `skill-creator` works through the test prompts one at a time and shows you the results in the conversation
* **Cowork and Claude Code**: it also runs the same prompts without the skill as a baseline, runs everything in parallel, and adds pass rates, timing, and token counts so you can compare the two. In Claude Code you install it as a plugin, as [Run evals with skill-creator](https://code.claude.com/docs/en/skills#run-evals-with-skill-creator) describes

If the skill is part of a plugin, you can also test the whole plugin from the Claude Code command line with [`claude plugin eval`](https://code.claude.com/docs/en/plugin-evals), which grades eval cases you write and compares against a run without the plugin.

## Best practices

Follow these practices when you write a skill:

* **Keep it focused**: create separate skills for different workflows. Several focused skills combine better than one large skill, and Claude can use more than one in a conversation
* **Write a specific description**: say when the skill applies and include the words a request for that task would use. Claude reads the description before deciding to load the skill
* **Start with instructions**: begin with Markdown instructions and add scripts only when a step needs code
* **Show the output you expect**: include example inputs and outputs so Claude can match them
* **Test after each change**: run the skill on a real request after each significant edit, as [Test your skill](#test-your-skill) describes

For more, the Agent Skills site covers [best practices for skill creation](https://agentskills.io/skill-creation/best-practices) and [writing descriptions that trigger reliably](https://agentskills.io/skill-creation/optimizing-descriptions) in depth.

## Example skills

Anthropic's [skills repository](https://github.com/anthropics/skills/tree/main/skills) has working skills you can read and copy. These four cover the common shapes, from instructions only to instructions with reference files and scripts:

* **[brand-guidelines](https://github.com/anthropics/skills/tree/main/skills/brand-guidelines)**: a single `SKILL.md` with no scripts or reference files. A good model for a skill that is only instructions, such as a style or formatting rule
* **[internal-comms](https://github.com/anthropics/skills/tree/main/skills/internal-comms)**: instructions plus an `examples/` folder of sample documents that `SKILL.md` tells Claude to consult, the pattern from [Add resources](#add-resources)
* **[pdf](https://github.com/anthropics/skills/tree/main/skills/pdf)**: instructions, two reference files for less common tasks, and a `scripts/` folder Claude runs to fill forms and extract tables, the pattern from [Add scripts](#add-scripts)
* **[skill-creator](https://github.com/anthropics/skills/tree/main/skills/skill-creator)**: the skill that helps you write and test other skills, described in [Measure whether the skill improves the output](#measure-whether-the-skill-improves-the-output)

Copy a skill's structure rather than its contents: keep the folder layout and frontmatter, and replace the instructions with your own.

## Share or package your skill

After your skill works, you can give it to other people on its own or as part of a plugin. People you share it with should be able to read what it does, so keep the instructions and scripts plain enough to review.

* **Share or publish one skill**: on Team and Enterprise plans, open the skill from [your skills](https://claude.ai/customize/skills/yours) and use the same **Share** and **Publish to org** controls that a plugin has. They work the way [sharing a plugin with specific people](/docs/plugins/share#share-a-plugin-with-specific-people) and [publishing a plugin to your organization](/docs/plugins/share#publish-a-plugin-to-your-organization) describe
* **Package skills and connectors together**: when you want several skills, or a skill plus the connector it uses, installed together, [build a plugin](/docs/plugins/build) that contains them

## Next steps

* [Skills in Claude Code](https://code.claude.com/docs/en/skills): create and test skills from the Claude Code CLI, including the `/skills` manager
* [Plugin structure and testing](/docs/plugins/build): package your skill as a plugin so other people can install it
* [Submit your plugin](/docs/plugins/submit): submit the plugin to the directory, where Anthropic checks it before it's listed