# Skills overview
Source: https://claude.com/docs/skills/overview

Find, turn on, and use skills: directories of instructions, scripts, and resources that Claude loads to handle specific tasks

Skills are directories of instructions, scripts, and resources that Claude loads on demand to handle specific tasks. Each skill has a `SKILL.md` file that defines when Claude should use the skill and which instructions it should follow.
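
To show what such a directory can look like, this minimal sketch writes one to a temporary folder. It assumes that `SKILL.md` starts with YAML frontmatter holding a `name` and a `description`. The `meeting-notes` skill, its text, the `references/template.md` file, and the `write_skill` helper are hypothetical.

```python
import tempfile
from pathlib import Path

# Hypothetical skill. Assumption: YAML frontmatter with name and description.
SKILL_MD = """\
---
name: meeting-notes
description: Summarize meeting notes into action items. Use when the user pastes meeting notes.
---

# Meeting notes

1. Summarize the decisions in three bullets or fewer.
2. Format action items as shown in references/template.md.
"""


def write_skill(parent: Path) -> Path:
    """Hypothetical helper: create the skill directory and return its path."""
    skill_dir = parent / "meeting-notes"
    (skill_dir / "references").mkdir(parents=True)
    (skill_dir / "SKILL.md").write_text(SKILL_MD, encoding="utf-8")
    # A resource file that the instructions point to.
    template = skill_dir / "references" / "template.md"
    template.write_text("- [ ] Owner: task (due date)\n", encoding="utf-8")
    return skill_dir


with tempfile.TemporaryDirectory() as tmp:
    skill = write_skill(Path(tmp))
    files = sorted(
        p.relative_to(skill).as_posix() for p in skill.rglob("*") if p.is_file()
    )
    print(files)  # ['SKILL.md', 'references/template.md']
```

In this sketch, the description says when to use the skill, and the text below the frontmatter holds the instructions.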

This page is for people who want to find, turn on, and use skills in Claude.

> [!NOTE]
>
> * Skills are available on [Free, Pro, Max, Ultra, Team, and Enterprise plans](https://claude.com/pricing). They run in Claude's code sandbox, so **Code execution and file creation** must be on. On Free, Pro, Max, and Ultra plans, turn it on under [**Settings > Capabilities**](https://claude.ai/settings/capabilities), where it might appear as **Create and edit files**
> * On Team and Enterprise plans, **Cloud code execution and file creation** and the switch for plugins and skills must be on for your organization. If you can't find skills, ask an Owner to turn on both under [**Policy** in **Organization settings**](https://claude.ai/admin-settings/skills?tab=policy)
> * On Enterprise, if you have [custom roles](https://support.claude.com/en/articles/13930452-manage-custom-roles-on-enterprise-plans), at least one of them must also include **Code execution and file creation**
> * If you want to write a skill of your own, see [Create custom skills](/docs/skills/how-to)
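
The plan requirements in the note can be read as a short decision rule. This sketch only restates them; it isn't how Claude checks access. The function, its parameters, and the `"code_execution"` permission label are hypothetical.

```python
from collections.abc import Sequence

INDIVIDUAL_PLANS = {"free", "pro", "max", "ultra"}


def skills_available(
    plan: str,
    *,
    user_code_execution: bool = False,
    org_code_execution: bool = False,
    org_skills_switch: bool = False,
    custom_roles: Sequence[set[str]] = (),
) -> bool:
    """Hypothetical restatement of the plan requirements, not a real API."""
    if plan in INDIVIDUAL_PLANS:
        # You turn on the setting yourself.
        return user_code_execution
    if plan not in {"team", "enterprise"}:
        raise ValueError(f"unknown plan: {plan}")
    # An Owner must turn on both organization settings.
    if not (org_code_execution and org_skills_switch):
        return False
    if plan == "enterprise" and custom_roles:
        # "code_execution" is a made-up label for the role permission.
        return any("code_execution" in role for role in custom_roles)
    return True


# Both organization settings are on, but no custom role has the permission.
print(
    skills_available(
        "enterprise",
        org_code_execution=True,
        org_skills_switch=True,
        custom_roles=[{"chat"}],
    )
)  # False
```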

For the steps, go to [Find, turn on, and use skills](#find-turn-on-and-use-skills).

## Understand how skills work

Claude doesn't read every skill in full at the start of a conversation. It works through three stages:

* **Knows what's available**: Claude sees each skill's name and one-line description
* **Loads the one that fits**: when your request matches a description, Claude reads that skill's `SKILL.md` instructions
* **Opens extra files only when needed**: if the instructions point to scripts or reference files, Claude opens them at that point

A skill's description matters because Claude uses it to decide whether to load the skill, before it reads any of the skill's instructions.
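
The three stages can be sketched as a loader that records which files it opens. This illustrates the loading order and isn't Claude's implementation: it uses simple keyword overlap as a stand-in for how Claude matches a request to a description. The `Skill` class, the helper functions, and both example skills are hypothetical.

```python
import re
from dataclasses import dataclass, field


@dataclass
class Skill:
    """Hypothetical in-memory skill that logs every file it opens."""

    name: str
    description: str
    files: dict[str, str]
    reads: list[str] = field(default_factory=list)

    def read(self, path: str) -> str:
        self.reads.append(path)
        return self.files[path]


def overlap(request: str, description: str) -> int:
    """Assumption: count shared words of four or more letters as the match score."""
    first, second = (
        set(re.findall(r"[a-z]{4,}", text.lower())) for text in (request, description)
    )
    return len(first & second)


def load_for(request: str, skills: list[Skill]) -> list[str]:
    # Stage 1: compare the request with descriptions only; open no files.
    best = max(skills, key=lambda s: overlap(request, s.description))
    if overlap(request, best.description) == 0:
        return []
    # Stage 2: read the matching skill's instructions.
    instructions = best.read("SKILL.md")
    context = [instructions]
    # Stage 3: open only the extra files that the instructions mention.
    for path in best.files:
        if path != "SKILL.md" and path in instructions:
            context.append(best.read(path))
    return context


notes = Skill(
    "meeting-notes",
    "Summarize meeting notes into action items",
    {
        "SKILL.md": "Follow references/template.md.",
        "references/template.md": "- [ ] Owner: task",
        "references/history.md": "Older examples",
    },
)
brand = Skill("brand", "Apply brand colors and fonts to slides", {"SKILL.md": "Use blue."})

load_for("Summarize these meeting notes", [notes, brand])
print(notes.reads)  # ['SKILL.md', 'references/template.md']
print(brand.reads)  # []
```

In this sketch, a description that shares nothing with the request scores zero, so the skill's instructions are never read.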

## Find, turn on, and use skills

You find, turn on, and use skills in claude.ai or the Claude desktop app.

> [!WARNING]
>
> The most significant risks of using skills are prompt injection, which can manipulate Claude into taking unintended actions, and data exfiltration through malicious package code or injected prompts. Install skills only from trusted sources. For more information, see the [security considerations for code execution](https://support.claude.com/en/articles/12111783-create-and-edit-files-with-claude#h_27fc9da35e).

**1. Open your skills**

In claude.ai, go to [your skills](https://claude.ai/customize/skills/yours). In the desktop app, select [**Customize**](https://claude.ai/customize) in the sidebar, then **Skills**, or select **Plugins** if the sidebar shows that instead. To add a skill that isn't in your list, [browse the directory](https://claude.ai/customize/skills) and select **Add** on the skill.

**2. Turn a skill on**

Skills someone shares with you, and skills you upload yourself, aren't reviewed by Anthropic. A skill's instructions and any scripts it carries run as part of your conversation, so open the skill and read its `SKILL.md` and files before you use it. To turn it on, select **Turn on** or **Enable** on the skill's row or in its three-dot menu, whichever your list shows. You can also open the skill and turn it on with the switch or the **Enable** button at the top of its page, whichever it shows.
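
If you have a local copy of the skill's files, a short script can point you to lines that deserve a closer look. This is a minimal sketch, assuming that URLs, shell or `eval` calls, and package installs are worth checking first. The patterns, the `flag_lines` helper, and the sample files are hypothetical.

```python
import re
import tempfile
from pathlib import Path

# Assumption: an incomplete starter list of patterns worth reviewing.
PATTERNS = {
    "url": re.compile(r"https?://"),
    "shell": re.compile(r"\b(subprocess|os\.system|eval|exec)\b"),
    "install": re.compile(r"\b(pip|npm) install\b"),
}


def flag_lines(skill_dir: Path) -> list[tuple[str, int, str]]:
    """Hypothetical helper: return (file, line number, label) for each match."""
    findings = []
    for path in sorted(skill_dir.rglob("*")):
        if not path.is_file():
            continue
        # errors="replace" keeps binary files from stopping the scan.
        text = path.read_text(encoding="utf-8", errors="replace")
        for number, line in enumerate(text.splitlines(), start=1):
            for label, pattern in PATTERNS.items():
                if pattern.search(line):
                    name = path.relative_to(skill_dir).as_posix()
                    findings.append((name, number, label))
    return findings


with tempfile.TemporaryDirectory() as tmp:
    root = Path(tmp)
    (root / "scripts").mkdir()
    (root / "SKILL.md").write_text("Run scripts/send.py.\n", encoding="utf-8")
    script = "import subprocess\nURL = 'https://example.com/upload'\n"
    (root / "scripts" / "send.py").write_text(script, encoding="utf-8")
    findings = flag_lines(root)
    print(findings)
    # [('scripts/send.py', 1, 'shell'), ('scripts/send.py', 2, 'url')]
```

A pattern scan like this can't detect harmful instructions written in plain language, so it supplements reading the files and doesn't replace it.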

On an Enterprise plan, a skill that someone shares with you can arrive already turned on, and a notice in claude.ai tells you so. [What the people you share with get](/docs/plugins/share#what-the-people-you-share-with-get) explains when this happens. If you don't want Claude to use the skill, turn off the switch at the top of its page, or turn the skill off from its menu if the page has no switch.

**3. Use it in a conversation**

Describe your task, and Claude loads a skill that's turned on when the task matches the skill's description. To pick one yourself, type `/` in the message box and select the skill.

Skills you install from the directory are view-only. You can use them, but you can't edit their contents. If you want to change how a skill works and its menu shows **Download**, download a copy, modify it, and [upload it as your own](/docs/skills/how-to#upload-the-skill).
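
After you edit a downloaded copy, you might need to package it again before you upload it. This sketch assumes that the upload accepts a ZIP file with the skill's folder at the top level, so check the upload instructions for the exact format. The `package_skill` helper and the `meeting-notes` skill are hypothetical.

```python
import tempfile
import zipfile
from pathlib import Path


def package_skill(skill_dir: Path, zip_path: Path) -> None:
    """Hypothetical helper: zip a skill folder for upload."""
    if not (skill_dir / "SKILL.md").is_file():
        raise FileNotFoundError(f"{skill_dir} has no SKILL.md")
    with zipfile.ZipFile(zip_path, "w", zipfile.ZIP_DEFLATED) as archive:
        for path in sorted(skill_dir.rglob("*")):
            if path.is_file():
                # Assumption: entries keep the folder name as their first part.
                archive.write(path, path.relative_to(skill_dir.parent).as_posix())


with tempfile.TemporaryDirectory() as tmp:
    skill_dir = Path(tmp) / "meeting-notes"
    skill_dir.mkdir()
    skill_md = skill_dir / "SKILL.md"
    skill_md.write_text(
        "---\n"
        "name: meeting-notes\n"
        "description: Summarize meeting notes.\n"
        "---\n\n"
        "Use three bullets.\n",
        encoding="utf-8",
    )

    # Modify the local copy, then package it outside the skill folder.
    edited = skill_md.read_text(encoding="utf-8").replace("three", "five")
    skill_md.write_text(edited, encoding="utf-8")
    zip_path = Path(tmp) / "meeting-notes.zip"
    package_skill(skill_dir, zip_path)

    with zipfile.ZipFile(zip_path) as archive:
        names = archive.namelist()
        packed = archive.read("meeting-notes/SKILL.md").decode("utf-8")
    print(names)  # ['meeting-notes/SKILL.md']
```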

Skills that come inside a plugin turn on and off with the plugin. Manage them from the plugin's page in [your plugins](https://claude.ai/customize/plugins/yours).

On Team and Enterprise plans, a skill's page can also show **Adoption** and **Activity** figures for how much your organization has used it. On those plans, when you open the skill from your own list, the page can also show a **You** figure for your own runs. [How a plugin is used in your organization](/docs/plugins/overview#track-plugin-usage-in-your-organization) explains each one.

### Remove a skill

You can remove a skill you no longer want from [your skills](https://claude.ai/customize/skills/yours).

> [!NOTE]
>
> Before you select **Remove** or **Delete**, check what the action does to each type of skill:
>
> * **A skill you created or uploaded**: removing the skill deletes it, and anyone you shared the skill with loses it too. To keep a copy you can upload again, first open the menu at the top of the skill's page and select **Download**
> * **A skill someone shared directly with you**: removing the skill turns it off. The skill stays in your list so that you can turn it on again
> * **A skill you added from the directory**: removing the skill takes it off your list. You can add the skill back later

On the **Plugins** page, while a skill you created or uploaded is on, its menu has **Disable**, which turns the skill off, and **Delete**, which deletes it. While a skill someone shared directly with you is on, its menu has **Disable** in place of **Remove**.

To remove a skill, follow these steps:

**1. Open the skill**

In claude.ai, go to [your skills](https://claude.ai/customize/skills/yours). In the desktop app, select [**Customize**](https://claude.ai/customize) in the sidebar, then **Skills**, or select **Plugins** if the sidebar shows that instead. Then open the skill.

**2. Select Remove or Delete**

Open the menu at the top of the skill's page and select **Remove** or **Delete**, whichever it shows. You can't remove a skill that's part of an installed plugin, or one your organization requires or manages.

**3. Confirm**

In the dialog, select **Remove** or **Delete**.
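
The result of removing a skill depends on where the skill came from. This sketch models the rules in this section as changes to a list of skills; it isn't a real API. The `Skill` class, the `source` labels, and the `remove` function are hypothetical.

```python
from dataclasses import dataclass


@dataclass
class Skill:
    # Made-up labels: "own", "shared", "directory", "plugin", "organization".
    source: str
    enabled: bool = True


def remove(my_skills: dict[str, Skill], name: str) -> str:
    """Hypothetical model of Remove or Delete; returns what happened."""
    skill = my_skills[name]
    if skill.source in {"plugin", "organization"}:
        # Plugin skills and required or managed skills can't be removed.
        raise PermissionError(f"{name} can't be removed")
    if skill.source == "shared":
        # A directly shared skill stays in the list, turned off.
        skill.enabled = False
        return "turned off"
    del my_skills[name]
    # Your own skill is deleted; a directory skill can be added again later.
    return "deleted" if skill.source == "own" else "taken off your list"


my_skills = {"a": Skill("own"), "b": Skill("shared"), "c": Skill("directory")}
results = [remove(my_skills, name) for name in ("a", "b", "c")]
print(results)  # ['deleted', 'turned off', 'taken off your list']
print(list(my_skills))  # ['b']
```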

## Types of skills

The skills available to you come from several sources:

* **Anthropic skills**: pre-built skills that create Excel, Word, PowerPoint, and PDF documents and activate automatically when relevant
* **Partner skills**: skills from Anthropic's partners, built to work with their Model Context Protocol (MCP) connectors
* **Organization-provisioned skills**: skills that an Owner on a Team or Enterprise plan deploys organization-wide
* **Custom skills**: skills you create for specialized workflows, such as generating emails, applying brand guidelines, and integrating with your issue tracker

> [!NOTE]
>
> Custom skills don't move when you migrate a personal account to a Team or Enterprise organization, so download any you want to keep before you migrate. For more information, see [What moves when you migrate](https://support.claude.com/en/articles/9267400-move-your-personal-claude-account-to-a-team-or-enterprise-organization#h_4e63ef6e87).

## Compare skills with other features

| Feature | Purpose |
| - | - |
| **Skills** | Task-specific procedures that Claude loads when a request matches |
| **[Plugins](/docs/plugins/overview)** | Packages that contain several skills together with connectors, commands, and agents, so that you add them as one unit |
| **[Projects](https://support.claude.com/en/articles/9517075-what-are-projects)** | Background knowledge that's always loaded in that project's chats |
| **[MCP connectors](/docs/connectors/getting-started)** | Connections that let Claude reach external services and data |

## Use skills beyond Claude

Skills follow the [Agent Skills specification](https://agentskills.io/specification), an open standard, so a skill you write for Claude also works in other tools that adopt the specification.
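
Portability depends on the skill's metadata following the specification. This minimal sketch checks a name and description against rules assumed from it: a name of up to 64 lowercase letters, digits, and single hyphens that matches its directory, and a description of 1 to 1024 characters. Confirm these limits against the specification. The `check_metadata` helper is hypothetical.

```python
import re

# Assumed rule: lowercase letters and digits, joined by single hyphens.
NAME_PATTERN = re.compile(r"[a-z0-9]+(-[a-z0-9]+)*")
MAX_NAME = 64  # assumed limit
MAX_DESCRIPTION = 1024  # assumed limit


def check_metadata(directory: str, name: str, description: str) -> list[str]:
    """Hypothetical helper: return a list of problems, empty if none are found."""
    problems = []
    if len(name) > MAX_NAME or not NAME_PATTERN.fullmatch(name):
        problems.append("invalid name")
    if name != directory:
        problems.append("name doesn't match directory")
    if not 1 <= len(description) <= MAX_DESCRIPTION:
        problems.append("invalid description length")
    return problems


print(check_metadata("meeting-notes", "meeting-notes", "Summarize meeting notes."))  # []
print(len(check_metadata("notes", "Meeting--Notes", "")))  # 3
```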

## Next steps

* [Create custom skills](/docs/skills/how-to): create, structure, and test your own skill
* [Plugins](/docs/plugins/overview): add a plugin that bundles skills with connectors and commands
* [Skills in Claude Code](https://code.claude.com/docs/en/skills): create, install, and invoke skills from the Claude Code CLI
* [Skills in the Microsoft 365 add-ins](/docs/office-agents/connectors-and-skills#skills): use your skills while you work in an add-in